# next-steps

After each turn, this plugin suggests up to three next prompts above the prompt box.

```
next:
  1: run the tests you just wrote
  2: do the same for the settings page
  3: /code-review high
  0: dismiss
```

Press `1`, `2` or `3` while the prompt box is empty (or click a suggestion) and that prompt is written into the box as a draft. Edit it, then press Enter yourself. `0` dismisses the suggestions. The top suggestion also appears as dim ghost text in the box, so Tab accepts it.

The plugin never submits a prompt on its own.
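
A minimal sketch of the `1`, `2` and `3` key handling, not the plugin's actual code. `KeyAction` and `actionForKey` are hypothetical names.

```typescript
// Hypothetical type: there is deliberately no "submit" action.
type KeyAction =
  | { kind: "fill"; text: string } // write text into the box as a draft
  | { kind: "passThrough" }; // the key picks no suggestion

// Hypothetical helper: decide what a key press does.
function actionForKey(key: string, boxText: string, suggestions: string[]): KeyAction {
  // 1, 2 and 3 pick a suggestion from an empty prompt box.
  if (boxText !== "" || suggestions.length === 0) return { kind: "passThrough" };
  if (key === "1" || key === "2" || key === "3") {
    // Keys are 1-based; there may be fewer than three suggestions.
    const index = Number(key) - 1;
    if (index < suggestions.length) return { kind: "fill", text: suggestions[index] };
  }
  return { kind: "passThrough" };
}

console.log(actionForKey("2", "", ["run the tests", "/code-review high"]));
```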

## How it works

It is a function-hooks plugin (`hooks/register.tsx`):

- `turn.complete`: forks the session with `$.model.fork` to ask for likely next prompts. The fork shares the session's prompt cache, so it costs about one short reply.
- `$.command.list`: the session's skills and slash commands (plugin, user and MCP ones with their descriptions) go into the fork's question, so a suggestion can take the form `/skill arguments`. A suggestion that names a command the session does not have is dropped.
- `ui.render` on `AbovePrompt`: draws the suggestions as buttons.
- Pressing a suggestion calls `$.prompt.fill` to write the draft; the top suggestion also goes to `$.prompt.suggest` for the ghost text.
- `turn.start`: hides the suggestions.
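
Dropping suggestions that name unknown commands can be sketched as a plain filter. This is an illustration, not the code in `hooks/register.tsx`: `keepRunnable` and `/deploy` are hypothetical, and it assumes the command names have already been reduced to strings without the leading `/`.

```typescript
// Hypothetical helper: drop suggestions that start with an unknown slash command.
// Assumption: commandNames holds bare names such as "code-review".
function keepRunnable(suggestions: string[], commandNames: string[]): string[] {
  const known = new Set(commandNames);
  return suggestions
    .filter((suggestion) => {
      const text = suggestion.trim();
      if (!text.startsWith("/")) return true; // plain prompts always pass
      // The command name runs from after "/" to the first whitespace.
      const commandName = text.slice(1).split(/\s+/)[0];
      return known.has(commandName);
    })
    .slice(0, 3); // show at most three
}

// "/deploy" is a hypothetical command this session does not have.
const kept = keepRunnable(
  ["run the tests you just wrote", "/deploy prod", "/code-review high"],
  ["code-review"],
);
console.log(kept);
```

Filtering before the cap means a dropped command does not use up one of the three slots.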

Suggestions are drawn only in the terminal. Other surfaces show nothing.

## Options

| Option | Default | What it does |
| --- | --- | --- |
| `minAnswerChars` | `80` | Skip suggestions after answers shorter than this many characters |
| `suggestSkills` | `true` | Tell the suggester which skills and slash commands the session has |
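
A minimal sketch of how the two options could shape the fork's question. Only the option names and defaults come from the table; `buildQuestion`, the `Command` shape and the question wording are hypothetical.

```typescript
interface Options {
  minAnswerChars: number;
  suggestSkills: boolean;
}

// Hypothetical shape for one skill or slash command.
interface Command {
  name: string;
  description?: string;
}

const defaults: Options = { minAnswerChars: 80, suggestSkills: true };

// Hypothetical helper: returns the question for the fork, or null to skip it.
function buildQuestion(
  answer: string,
  commands: Command[],
  options: Options = defaults,
): string | null {
  // Answers shorter than the threshold get no suggestions.
  if (answer.length < options.minAnswerChars) return null;

  const ask = "Suggest up to three likely next prompts."; // assumed wording
  if (!options.suggestSkills || commands.length === 0) return ask;

  // One line per command, with its description when it has one.
  const lines = commands.map((command) =>
    command.description ? `/${command.name}: ${command.description}` : `/${command.name}`,
  );
  return `${ask}\nAvailable commands:\n${lines.join("\n")}`;
}

console.log(buildQuestion("Done.", [{ name: "code-review" }])); // null
```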
